<!-- Copyright 2026 Anthropic PBC -->
<!-- SPDX-License-Identifier: Apache-2.0 -->

# Solutions

Finished versions of the files the workshop leaves as `TODO(workshop-N)` stubs, at the same paths they have in the app:

| TODOs | File | What it implements |
|---|---|---|
| 1, 7 | `src/lib/orchestrator.ts` | The `user.message` send and the dispatch handler |
| 2 | `src/app/api/desk/stream/route.ts` | The SSE event-stream proxy |
| 3, 4 | `src/lib/provision.ts` | The analyst coordinator and the `dispatch_analysts` tool |
| 5 | `src/lib/analysis.ts` | The memory-store mount on analyst sessions |
| 6 | `src/lib/sessions.ts` | The `user.define_outcome` kickoff |

Stuck on a stub? Compare your version with the matching file here, or copy the solution over the app's file. (These copies are excluded from the app's build: they're reference material, not code the server runs.)
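
As a minimal sketch of that compare-or-copy step, the snippet below maps a TODO number to its file and builds the matching `diff` and `cp` commands. It assumes you run those commands from the app root and that this directory sits there as `solutions/`. The names `FILE_BY_TODO`, `SOLUTIONS_DIR`, and `solutionCommands` are hypothetical, not part of the app.

```typescript
// Hypothetical lookup: TODO number -> app path, taken from the table above.
const FILE_BY_TODO: Record<number, string> = {
  1: "src/lib/orchestrator.ts",
  2: "src/app/api/desk/stream/route.ts",
  3: "src/lib/provision.ts",
  4: "src/lib/provision.ts",
  5: "src/lib/analysis.ts",
  6: "src/lib/sessions.ts",
  7: "src/lib/orchestrator.ts",
};

// Assumption: this directory is `solutions/`, relative to the app root.
const SOLUTIONS_DIR = "solutions";

// Hypothetical helper: builds the shell commands as strings, runs nothing.
function solutionCommands(todo: number): { compare: string; copy: string } {
  const file = FILE_BY_TODO[todo];
  if (file === undefined) {
    throw new RangeError(`No solution for TODO(workshop-${todo})`);
  }
  // Solutions mirror the app's paths, so only a prefix is needed.
  const solved = `${SOLUTIONS_DIR}/${file}`;
  return {
    compare: `diff -u ${file} ${solved}`, // show what your version is missing
    copy: `cp ${solved} ${file}`, // overwrite your version with the solution
  };
}

console.log(solutionCommands(6).compare);
// prints: diff -u src/lib/sessions.ts solutions/src/lib/sessions.ts
```

Copying replaces the whole file, so taking the solution for TODO 1 also fills in TODO 7, and taking the one for TODO 3 also fills in TODO 4.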
